# gopls-lsp

Go language server (gopls) integration for Claude Code, providing code intelligence, refactoring, and analysis.

## Supported Extensions
`.go`

## Installation

Install gopls using the Go toolchain:

```bash
go install golang.org/x/tools/gopls@latest
```

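Make sure the directory that `go install` writes binaries to is in your `PATH`. That is `$GOBIN` if it is set, otherwise `$GOPATH/bin` (or `$HOME/go/bin` when `GOPATH` is not set).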
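
One way to do this is sketched here for bash on Linux or macOS. It works out the install directory, adds it to `PATH`, and checks that `gopls` can be found. The `go_bin_dir` helper is hypothetical (it is not part of Go or this plugin), and it assumes `GOBIN` and `GOPATH` are set as environment variables rather than with `go env -w`.

```bash
# Hypothetical helper: print the directory where `go install` places binaries.
# Assumption: GOBIN/GOPATH come from the environment, not from `go env -w`.
go_bin_dir() {
  if [ -n "${GOBIN:-}" ]; then
    echo "$GOBIN"
  else
    local gopath="${GOPATH:-$HOME/go}"
    # GOPATH can be a colon-separated list; use its first entry.
    echo "${gopath%%:*}/bin"
  fi
}

# Append the directory to PATH only if it is not already there.
bin_dir="$(go_bin_dir)"
case ":$PATH:" in
  *":$bin_dir:"*) ;;
  *) export PATH="$PATH:$bin_dir" ;;
esac

# Check whether gopls now resolves from PATH.
if command -v gopls >/dev/null 2>&1; then
  gopls version
else
  echo "gopls not found; expected it in $bin_dir"
fi
```

This changes `PATH` for the current shell only. To keep the change, add the directory to `PATH` in your shell profile (for example, `~/.bashrc`).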

## More Information
- [gopls Documentation](https://pkg.go.dev/golang.org/x/tools/gopls)
- [GitHub Repository](https://github.com/golang/tools/tree/master/gopls)
